# Debugging
Source: https://modelcontextprotocol.io/docs/2026-07-28/tools/debugging

A comprehensive guide to debugging Model Context Protocol (MCP) integrations

Effective debugging is essential when developing MCP servers or integrating
them with applications. This guide covers the debugging tools and approaches
available in the MCP ecosystem.

## Debugging tools overview

MCP provides several tools for debugging at different levels:

1. **[MCP Inspector](/docs/2026-07-28/tools/inspector)**: interactive, transport-agnostic
   testing UI. Connect to stdio or Streamable HTTP servers, invoke
   [tools](/specification/2026-07-28/server/tools),
   [prompts](/specification/2026-07-28/server/prompts), and
   [resources](/specification/2026-07-28/server/resources), and watch the
   notification stream. This should be your first stop.
2. **Server logging**: structured logs to stderr (stdio transport) or via
   [OpenTelemetry](https://opentelemetry.io/) (all transports).
   Logging over the protocol (`notifications/message`) is
   [deprecated](/specification/2026-07-28/deprecated) as of protocol version `2026-07-28`.
3. **Client developer tools**: most MCP clients expose logs and connection
   state. See [Debugging in Claude Desktop](#debugging-in-claude-desktop)
   below for one example, or consult your client's documentation.

## Implementing logging

### Server-side logging

When a server uses the local
[stdio transport](/specification/2026-07-28/basic/transports/stdio), the host
application automatically captures all messages the server logs to stderr
(standard error).

> [!WARNING]
>
> Local MCP servers should not log to stdout (standard output). The stdio
> transport uses stdout for protocol messages, so log output corrupts them.
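
Stray stdout output can also come from a dependency rather than your own code.
The following is a minimal sketch of one way to contain it. `noisy_lookup`,
`handle_request`, and the `result` payload are hypothetical, and in practice an
SDK would write the response for you.

```python
import contextlib
import json
import sys


def noisy_lookup(key: str) -> str:
    """Hypothetical stand-in for third-party code that prints progress."""
    print(f"looking up {key}...")
    return key.upper()


def handle_request(request_id: int, key: str) -> None:
    """Hypothetical handler that keeps stdout free of log output."""
    # Inside this block, print() writes to stderr instead of stdout.
    with contextlib.redirect_stdout(sys.stderr):
        value = noisy_lookup(key)

    # Only the JSON-RPC message reaches stdout (the payload is illustrative).
    response = {"jsonrpc": "2.0", "id": request_id, "result": {"value": value}}
    print(json.dumps(response), flush=True)
```

`redirect_stdout` swaps the process-wide `sys.stdout`, so keep the block short
and avoid `await` inside it. It does not affect child processes or native code
that writes to the file descriptor directly.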

For servers using the
[Streamable HTTP transport](/specification/2026-07-28/basic/transports/streamable-http),
stderr is not captured by the client. Use your own server-side log aggregation
or [OpenTelemetry](https://opentelemetry.io/) for logs, and standard HTTP
tooling (curl, browser DevTools Network panel) to inspect requests and SSE
streams.
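
A raw SSE capture (for example, saved from `curl -N`) is easier to read once
the JSON-RPC messages are extracted. This sketch assumes each event's `data`
field holds one JSON message; `iter_sse_messages` and the sample capture are
hypothetical.

```python
import json
from collections.abc import Iterable, Iterator


def iter_sse_messages(lines: Iterable[str]) -> Iterator[dict]:
    """Hypothetical helper: yield the JSON payload of each SSE event."""
    data: list[str] = []
    for raw in lines:
        line = raw.rstrip("\r\n")
        if line == "":
            # A blank line ends the event; its data lines join with newlines.
            payload = "\n".join(data)
            data = []
            if payload.strip():
                yield json.loads(payload)
        elif line.startswith("data:"):
            # SSE strips one optional space after the colon.
            data.append(line[len("data:"):].removeprefix(" "))
        # Comments (":") and other fields (event, id, retry) are ignored.


# Hypothetical capture with one comment line and one event.
capture = [
    ": keep-alive\n",
    "event: message\n",
    'data: {"jsonrpc": "2.0", "id": 1, "result": {}}\n',
    "\n",
]
for message in iter_sse_messages(capture):
    print(message)  # {'jsonrpc': '2.0', 'id': 1, 'result': {}}
```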

For all [transports](/specification/2026-07-28/basic/transports), record what the
server is doing as it runs. For example, to write to stderr:

```python Python theme={null}
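import logging
import sys

from mcp.server import MCPServer

# Send INFO and above to stderr; stdout is reserved for protocol messages.
logging.basicConfig(stream=sys.stderr, level=logging.INFO)
logger = logging.getLogger(__name__)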

mcp = MCPServer("reports")


@mcp.tool()
async def fetch_report(report_id: str) -> str:
    """Fetch a report by id."""
    logger.info("Fetching report %s", report_id)
    return f"Report {report_id} is ready."
```

```typescript TypeScript theme={null}
import { McpServer } from "@modelcontextprotocol/server";
import { z } from "zod";

const server = new McpServer({ name: "reports", version: "1.0.0" });

server.registerTool(
  "fetch_report",
  {
    description: "Fetch a report by id.",
    inputSchema: z.object({ reportId: z.string() }),
  },
  async ({ reportId }) => {
    // console.error writes to stderr; console.log would write to stdout.
    console.error(`Fetching report ${reportId}`);
    return {
      content: [{ type: "text", text: `Report ${reportId} is ready.` }],
    };
  },
);
```

Important events to log:

* Startup steps
* Resource access
* Tool execution
* Error conditions
* Performance metrics
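
Tool execution, errors, and timing can be covered in one place with a
decorator. This is a sketch using only the standard library; `logged` is a
hypothetical helper, not part of any MCP SDK.

```python
import asyncio
import functools
import logging
import sys
import time

logging.basicConfig(stream=sys.stderr, level=logging.INFO)
logger = logging.getLogger("reports")


def logged(func):
    """Hypothetical decorator: log start, failure, and duration of a call."""

    @functools.wraps(func)  # Keep the name, docstring, and annotations.
    async def wrapper(*args, **kwargs):
        start = time.perf_counter()
        logger.info("%s started", func.__name__)
        try:
            return await func(*args, **kwargs)
        except Exception:
            # Record the stack trace, then let the error propagate.
            logger.exception("%s failed", func.__name__)
            raise
        finally:
            elapsed_ms = (time.perf_counter() - start) * 1000
            logger.info("%s took %.1f ms", func.__name__, elapsed_ms)

    return wrapper


@logged
async def fetch_report(report_id: str) -> str:
    """Fetch a report by id."""
    return f"Report {report_id} is ready."


if __name__ == "__main__":
    asyncio.run(fetch_report("42"))
```

To use it on a tool, place `@logged` below `@mcp.tool()`, then confirm in the
Inspector that the tool's input schema is unchanged.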

## Common issues

The examples below use Claude Desktop's
[`claude_desktop_config.json`](/docs/2026-07-28/develop/connect-local-servers); the same
principles apply to any stdio-based MCP client.

### Working directory

When an MCP client launches a stdio server:

* The server's working directory may be unpredictable (such as `/` on macOS),
  since the client itself could have been started from anywhere
* Always use absolute paths in your configuration and `.env` files so they
  resolve the same way on every launch
* When you test a server directly from the command line, the working directory
  is wherever you run the command

For example, in `claude_desktop_config.json`, use an absolute path:

```json theme={null}
{
  "mcpServers": {
    "filesystem": {
      "command": "npx",
      "args": [
        "-y",
        "@modelcontextprotocol/server-filesystem@2.4.1",
        "/Users/username/data"
      ]
    }
  }
}
```

Avoid relative paths like `./data`.
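
Server code can also defend itself by anchoring relative paths to a known
directory instead of the working directory. A minimal sketch, assuming the
server's files live next to its source; `server_dir` and `resolve_path` are
hypothetical helpers.

```python
from pathlib import Path


def server_dir() -> Path:
    """Hypothetical helper: the directory containing this source file."""
    return Path(__file__).resolve().parent


def resolve_path(raw: str, base: Path) -> Path:
    """Hypothetical helper: resolve raw against base, not the working directory."""
    path = Path(raw).expanduser()  # Expand a leading "~".
    if path.is_absolute():
        return path
    # base must be absolute for the result to be independent of the cwd.
    return (base / path).resolve()
```

With this, `resolve_path("./data", server_dir())` points to the same directory
whether the server was launched by a client or from your shell.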

### Environment variables

MCP servers launched over stdio inherit only a limited subset of environment
variables automatically (the exact set is platform-dependent).

To override the default variables or provide your own, you can specify an
`env` key in `claude_desktop_config.json`:

```json theme={null}
{
  "mcpServers": {
    "myserver": {
      "command": "mcp-server-myapp",
      "env": {
        "MYAPP_API_KEY": "some_key"
      }
    }
  }
}
```
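
Because a variable set in your shell may never reach the server, it helps to
check required variables at startup and fail with a clear message. This sketch
reuses `MYAPP_API_KEY` from the config above; the function names are
hypothetical.

```python
import os
import sys
from collections.abc import Iterable, Mapping

REQUIRED_VARS = ("MYAPP_API_KEY",)


def missing_vars(required: Iterable[str], env: Mapping[str, str]) -> list[str]:
    """Hypothetical helper: names that are unset or empty in env."""
    return [name for name in required if not env.get(name)]


def check_environment(env: Mapping[str, str] = os.environ) -> None:
    """Hypothetical startup check: exit if a required variable is missing."""
    missing = missing_vars(REQUIRED_VARS, env)
    if missing:
        # sys.exit with a string prints it to stderr and exits with status 1.
        # Report names only, never values.
        sys.exit(f"Missing environment variables: {', '.join(missing)}")
```

Call `check_environment()` before starting the server so the message appears
in the client's captured stderr.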

### Server startup

Common startup problems:

1. **Path Issues**
   * Incorrect server executable path (try an absolute path for `command`)
   * Missing required files
   * Permission problems

2. **Configuration Errors**
   * Invalid JSON syntax
   * Missing required fields
   * Type mismatches

3. **Environment Problems**
   * Missing environment variables
   * Incorrect variable values
   * Permission restrictions
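
Several of these problems can be caught before restarting the client. The
sketch below checks a config against the shape used in this guide's examples;
`check_config` is hypothetical, and the type rules are inferred from those
examples rather than from a published schema.

```python
import json
import shutil


def check_config(text: str) -> list[str]:
    """Hypothetical linter: return the problems found in a client config."""
    try:
        config = json.loads(text)
    except json.JSONDecodeError as exc:
        return [f"invalid JSON at line {exc.lineno}, column {exc.colno}: {exc.msg}"]

    servers = config.get("mcpServers") if isinstance(config, dict) else None
    if not isinstance(servers, dict):
        return ["'mcpServers' is missing or is not an object"]

    problems = []
    for name, entry in servers.items():
        if not isinstance(entry, dict):
            problems.append(f"{name}: entry is not an object")
            continue

        command = entry.get("command")
        if not isinstance(command, str):
            problems.append(f"{name}: 'command' is missing or is not a string")
        elif shutil.which(command) is None:
            # which() searches PATH (or checks a path) for an executable file.
            problems.append(f"{name}: '{command}' not found or not executable")

        # Assumption: args is a list of strings and env maps names to strings.
        args = entry.get("args", [])
        if not (isinstance(args, list) and all(isinstance(a, str) for a in args)):
            problems.append(f"{name}: 'args' must be a list of strings")
        env = entry.get("env", {})
        if not (isinstance(env, dict) and all(isinstance(v, str) for v in env.values())):
            problems.append(f"{name}: 'env' values must be strings")
    return problems
```

The lookup uses your shell's `PATH`, which may differ from the client's, so a
passing check does not replace an absolute `command` path.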

### Connection problems

When servers fail to connect:

1. Check the client logs
2. Verify that the server process is running
3. Test the server standalone with [Inspector](/docs/2026-07-28/tools/inspector)
4. Verify
   [protocol compatibility](/docs/2026-07-28/learn/versioning#negotiation): call
   [`server/discover`](/specification/2026-07-28/server/discover) to see which
   protocol versions the server supports. An
   `UnsupportedProtocolVersionError` (`-32022`) lists the server's supported
   versions in its `data` field
5. Check the
   [per-request `_meta` fields](/specification/2026-07-28/basic/index#_meta):
   every request must carry `io.modelcontextprotocol/protocolVersion` and
   `io.modelcontextprotocol/clientCapabilities`, and clients should also
   include `io.modelcontextprotocol/clientInfo`. A request missing either
   required field is rejected with error `-32602` (Invalid params), the same
   code returned for many other malformed inputs. If the server needs a
   capability the request's `clientCapabilities` did not declare, such as
   [elicitation](/specification/2026-07-28/client/elicitation), it returns a
   `MissingRequiredClientCapabilityError` (`-32021`) naming the missing
   capabilities. Inspect the request's `_meta` and the
   [`server/discover`](/specification/2026-07-28/server/discover) response to
   verify both sides declared what you expect
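
Steps 4 and 5 can be sketched as two small checks to run against captured
messages. The `_meta` keys and error codes come from the steps above. The
helper names and hint text are hypothetical, `_meta` is assumed to sit under
`params`, and `data` is printed as-is because its layout varies by error.

```python
PREFIX = "io.modelcontextprotocol/"
REQUIRED_META = (PREFIX + "protocolVersion", PREFIX + "clientCapabilities")

# Hypothetical hints keyed by JSON-RPC error code.
HINTS = {
    -32022: "unsupported protocol version",
    -32021: "missing required client capability",
    -32602: "invalid params (check _meta, but other inputs can cause this)",
}


def missing_meta(request: dict) -> list[str]:
    """Hypothetical helper: required _meta keys absent from a request."""
    # Assumption: _meta is nested under the request's params.
    meta = request.get("params", {}).get("_meta", {})
    return [key for key in REQUIRED_META if key not in meta]


def explain_error(response: dict) -> str:
    """Hypothetical helper: summarize a JSON-RPC error response."""
    error = response["error"]
    hint = HINTS.get(error["code"], "not a connection-specific code")
    return f"{error['code']}: {hint}; data={error.get('data')!r}"


request = {
    "jsonrpc": "2.0",
    "id": 1,
    "method": "server/discover",
    "params": {"_meta": {PREFIX + "protocolVersion": "2026-07-28"}},
}
print(missing_meta(request))  # ['io.modelcontextprotocol/clientCapabilities']
```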

## Debugging in Claude Desktop

Claude Desktop is one of many MCP clients. It is available on
macOS, Windows, and Linux.

### Checking server status

Click the plus icon in the chat input, then find your server under
**Connectors** or **Plugins**.

### Viewing logs

Log files are written to:

* macOS: `~/Library/Logs/Claude`
* Windows: `%APPDATA%\Claude\logs`
* Linux: `~/.config/Claude/logs`

```bash macOS theme={null}
tail -n 20 -F ~/Library/Logs/Claude/mcp*.log
```

```bash Linux theme={null}
tail -n 20 -F ~/.config/Claude/logs/mcp*.log
```

```powershell Windows theme={null}
type "$env:AppData\Claude\logs\mcp*.log"
```

The logs capture:

* Server connection events
* Configuration issues
* Runtime errors
* Message exchanges
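
To search all MCP logs at once on any platform, a short script can combine the
locations listed above. This is a sketch: `log_dir` and `find_lines` are
hypothetical, and matching on the word "error" is a heuristic, not a guarantee
about the log format.

```python
import os
import sys
from pathlib import Path


def log_dir(platform: str = sys.platform) -> Path:
    """Hypothetical helper: Claude Desktop's log directory for a platform."""
    if platform == "darwin":
        return Path.home() / "Library" / "Logs" / "Claude"
    if platform == "win32":
        return Path(os.environ["APPDATA"]) / "Claude" / "logs"
    return Path.home() / ".config" / "Claude" / "logs"  # Linux


def find_lines(directory: Path, needle: str = "error") -> list[str]:
    """Hypothetical helper: case-insensitive search across mcp*.log files."""
    matches = []
    for path in sorted(directory.glob("mcp*.log")):
        # errors="replace" keeps undecodable bytes from aborting the search.
        with path.open(encoding="utf-8", errors="replace") as handle:
            for number, line in enumerate(handle, start=1):
                if needle.lower() in line.lower():
                    matches.append(f"{path.name}:{number}: {line.rstrip()}")
    return matches


if __name__ == "__main__":
    print("\n".join(find_lines(log_dir())))
```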

### Using Chrome DevTools

Access Chrome's developer tools inside Claude Desktop to investigate
client-side errors:

1. Create a `developer_settings.json` file with `allowDevTools` set to `true`:

   ```bash macOS theme={null}
   echo '{"allowDevTools": true}' > ~/Library/Application\ Support/Claude/developer_settings.json
   ```

   ```powershell Windows theme={null}
   '{"allowDevTools": true}' | Set-Content "$env:AppData\Claude\developer_settings.json"
   ```

2. Open DevTools: `Command-Option-I` (macOS) or `Ctrl+Alt+I` (Windows)

Note: You'll see two DevTools windows:

* Main content window
* App title bar window

Use the Console panel to inspect client-side errors.

Use the Network panel to inspect:

* Message payloads
* Connection timing
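
The shell commands in step 1 overwrite any existing `developer_settings.json`.
If the file already has other keys, a sketch like this preserves them;
`enable_devtools` is hypothetical and assumes the file holds a JSON object.

```python
import json
from pathlib import Path


def enable_devtools(path: Path) -> dict:
    """Hypothetical helper: set allowDevTools without dropping other keys."""
    settings = {}
    if path.exists():
        # utf-8-sig also accepts files saved with a byte order mark.
        settings = json.loads(path.read_text(encoding="utf-8-sig"))
    settings["allowDevTools"] = True
    path.parent.mkdir(parents=True, exist_ok=True)
    path.write_text(json.dumps(settings, indent=2) + "\n", encoding="utf-8")
    return settings
```

Pass it the platform-specific path from step 1.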

## Debugging workflow

### Development cycle

1. Initial Development
   * Use [Inspector](/docs/2026-07-28/tools/inspector) for basic testing
   * Implement core functionality
   * Add logging points

2. Integration Testing
   * Test in your target MCP client
   * Monitor logs
   * Check error handling

### Testing changes

To test changes efficiently:

* **Configuration changes**: Restart the MCP client
* **Server code changes**: Restart the client (for Claude Desktop, fully quit
  and reopen; closing the window is not enough)
* **Quick iteration**: Use [Inspector](/docs/2026-07-28/tools/inspector) during
  development
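
For a scriptable check between edits, you can launch a stdio server, send one
`server/discover` request, and confirm that stdout contains only JSON. This
sketch assumes newline-delimited messages, `_meta` under `params`, and a server
that replies and then exits when stdin closes; `smoke_test` is hypothetical.

```python
import json
import subprocess


def smoke_test(command: list[str], timeout: float = 10.0) -> list[dict]:
    """Hypothetical check: send one request and parse every stdout line."""
    request = {
        "jsonrpc": "2.0",
        "id": 1,
        "method": "server/discover",
        "params": {
            "_meta": {
                "io.modelcontextprotocol/protocolVersion": "2026-07-28",
                "io.modelcontextprotocol/clientCapabilities": {},
            }
        },
    }
    # run() closes stdin after writing and raises TimeoutExpired on a hang.
    proc = subprocess.run(
        command,
        input=json.dumps(request) + "\n",
        capture_output=True,
        text=True,
        timeout=timeout,
    )

    messages = []
    for line in filter(str.strip, proc.stdout.splitlines()):
        try:
            messages.append(json.loads(line))
        except json.JSONDecodeError:
            raise RuntimeError(
                f"non-JSON output on stdout: {line!r}\nstderr:\n{proc.stderr}"
            ) from None
    return messages
```

Pass the same `command` and `args` as your client config, for example
`smoke_test(["mcp-server-myapp"])`. An empty list means the server produced no
reply before exiting.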

## Best practices

### Logging strategy

1. **Structured Logging**
   * Use consistent formats
   * Include context
   * Add timestamps
   * Track request IDs

2. **Error Handling**
   * Log stack traces
   * Include error context
   * Track error patterns
   * Monitor recovery

3. **Performance Tracking**
   * Log operation timing
   * Monitor resource usage
   * Track message sizes
   * Measure latency
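
One way to get consistent formats, timestamps, request IDs, and stack traces is
to emit one JSON object per log line. A minimal sketch using the standard
library; `JsonFormatter`, `request_id`, and the field names are illustrative
choices, not an MCP convention.

```python
import contextvars
import json
import logging
import sys
from datetime import datetime, timezone

# Hypothetical per-request context; each asyncio task gets its own copy.
request_id = contextvars.ContextVar("request_id", default=None)


class JsonFormatter(logging.Formatter):
    """Hypothetical formatter: one JSON object per log record."""

    def format(self, record: logging.LogRecord) -> str:
        created = datetime.fromtimestamp(record.created, timezone.utc)
        entry = {
            "time": created.isoformat(),
            "level": record.levelname,
            "logger": record.name,
            "request_id": request_id.get(),
            "message": record.getMessage(),
        }
        if record.exc_info:
            # Keep the stack trace inside the same single-line entry.
            entry["traceback"] = self.formatException(record.exc_info)
        return json.dumps(entry)


handler = logging.StreamHandler(sys.stderr)
handler.setFormatter(JsonFormatter())
logger = logging.getLogger("reports")
logger.addHandler(handler)
logger.setLevel(logging.INFO)
logger.propagate = False  # Avoid duplicate output from root handlers.

request_id.set(1)
logger.info("Fetching report %s", "42")
```

Setting `request_id` once when a request arrives tags later log lines from that
task without passing the ID through every function.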

### Security considerations

When debugging:

1. **Sensitive Data**
   * Sanitize logs
   * Protect credentials
   * Mask personal information

2. **Access Control**
   * Verify permissions
   * Check authentication
   * Monitor access patterns
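
Log sanitization can be applied centrally in a formatter, which also covers
stack traces. The sketch below is a safety net under narrow assumptions: the
patterns, `redact`, and `RedactingFormatter` are hypothetical and catch only a
few common shapes of secret.

```python
import logging
import re
import sys

# Illustrative patterns only; extend them for the secrets your server handles.
PATTERNS = [
    (re.compile(r"(?i)(bearer\s+)\S+"), r"\1[REDACTED]"),
    (
        re.compile(r"(?i)((?:api[_-]?key|token|password)\s*[=:]\s*)\S+"),
        r"\1[REDACTED]",
    ),
    (re.compile(r"[\w.+-]+@[\w-]+(?:\.[\w-]+)*\.[A-Za-z]{2,}"), "[EMAIL]"),
]


def redact(text: str) -> str:
    """Hypothetical helper: mask credentials and email addresses."""
    for pattern, replacement in PATTERNS:
        text = pattern.sub(replacement, text)
    return text


class RedactingFormatter(logging.Formatter):
    """Hypothetical formatter: redact the fully formatted record."""

    def format(self, record: logging.LogRecord) -> str:
        return redact(super().format(record))


handler = logging.StreamHandler(sys.stderr)
handler.setFormatter(RedactingFormatter("%(levelname)s %(message)s"))
logging.getLogger().addHandler(handler)

print(redact("MYAPP_API_KEY=some_key"))  # MYAPP_API_KEY=[REDACTED]
```

Pattern matching misses secrets in unexpected formats, so not logging them in
the first place remains the safer default.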

For a full treatment of MCP attack vectors and mitigations, see
[Security Best Practices](/docs/2026-07-28/tutorials/security/security_best_practices).

## Getting help

When encountering issues:

1. **First Steps**
   * Check server logs
   * Test with [Inspector](/docs/2026-07-28/tools/inspector)
   * Review configuration
   * Verify environment

2. **Support Channels**
   * [GitHub issues](https://github.com/modelcontextprotocol/modelcontextprotocol/issues)
   * [GitHub discussions](https://github.com/modelcontextprotocol/modelcontextprotocol/discussions)

3. **Providing Information**
   * Log excerpts (with sensitive data removed)
   * Configuration files (with credentials removed)
   * Steps to reproduce
   * Environment details
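
Configuration files often hold credentials in `env`, so it is worth masking
those values before posting publicly. A minimal sketch, assuming the config
shape used in this guide; `scrub_config` and `environment_details` are
hypothetical helpers.

```python
import json
import platform


def scrub_config(text: str) -> str:
    """Hypothetical helper: keep env variable names but mask their values."""
    config = json.loads(text)
    for entry in config.get("mcpServers", {}).values():
        if "env" in entry:
            entry["env"] = {name: "[REDACTED]" for name in entry["env"]}
    return json.dumps(config, indent=2)


def environment_details() -> str:
    """Hypothetical helper: OS and Python version for a bug report."""
    return f"OS: {platform.platform()}\nPython: {platform.python_version()}"
```

This leaves `args` untouched, so review them by hand for tokens or personal
paths before sharing.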

## Next steps

* [MCP Inspector](/docs/2026-07-28/tools/inspector): Learn to use the MCP
  Inspector
* [Build an MCP server](/docs/2026-07-28/develop/build-server): Walk through
  building a server from scratch
* [Connect local servers](/docs/2026-07-28/develop/connect-local-servers): Full
  `claude_desktop_config.json` reference and troubleshooting