# MCP Inspector
Source: https://modelcontextprotocol.io/docs/2026-07-28/tools/inspector

Interactive developer tooling for testing and debugging MCP servers in the browser, on the command line, or in a terminal UI.

The [MCP Inspector](https://github.com/modelcontextprotocol/inspector) is the reference developer tool for testing and debugging [MCP servers](/docs/2026-07-28/learn/server-concepts). It ships as a single package, `@modelcontextprotocol/inspector`, providing **three clients behind one binary**:

| Client | Invocation | What it's for |
| - | - | - |
| **Web** | `npx @modelcontextprotocol/inspector` | A full graphical inspector in the browser. The default, and the richest surface. |
| **CLI** | `npx @modelcontextprotocol/inspector --cli` | A scriptable, machine-readable client for CI, shell pipelines, and coding agents. |
| **TUI** | `npx @modelcontextprotocol/inspector --tui` | An interactive terminal UI, for when a browser isn't available or wanted. |

All three are built on the same shared core, so a connection behaves identically across them: the same transports, the same configuration files, the same OAuth state on disk, and the same [protocol-era](/docs/2026-07-28/tools/inspector/protocol-eras) negotiation (legacy vs. modern 2026-07-28).
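
Because the core is shared, switching clients against a local stdio server should mostly come down to changing the mode flag. Here is a minimal sketch of that idea. The `inspect` function and the `SERVER_ENTRY` variable are hypothetical names for illustration, not part of the package, and the server path is a placeholder.

```bash theme={null}
# Placeholder: point this at your own server's entry file
SERVER_ENTRY="path/to/server/index.js"

# Hypothetical helper: open the same stdio server in the chosen client
inspect() {
  case "${1:-}" in
    web|cli|tui)
      mode="$1"
      shift
      # The mode flag goes first; any remaining arguments follow the server command
      npx @modelcontextprotocol/inspector "--$mode" node "$SERVER_ENTRY" "$@"
      ;;
    *)
      echo "usage: inspect web|cli|tui [args...]" >&2
      return 2
      ;;
  esac
}
```

With that defined, `inspect web`, `inspect tui`, and `inspect cli --method tools/list` all target the same server.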

The package also installs **`mcpdo`**, an experimental [connection client](/docs/2026-07-28/tools/inspector/mcpdo) built on the same core. It connects to a server once and keeps that connection open across many commands.

Beyond the base protocol, the Inspector supports the official [MCP Apps](/extensions/apps/overview) (rendered in the web client), [Skills](/extensions/skills/overview), [Tasks](/extensions/tasks/overview), [Events](/extensions/events/overview), and [Enterprise-Managed Authorization](/extensions/auth/enterprise-managed-authorization) extensions. See the [Extension Support Matrix](/extensions/client-matrix) for what other clients support.

The Inspector also reads [Server Cards](/seps/2127-mcp-server-cards) (SEP-2127) to import, compare, and check HTTP servers; see the web client's [Server Cards](/docs/2026-07-28/tools/inspector/web#server-cards) section.

![MCP Inspector web client with the monitoring sidebar pinned](https://mintcdn.com/mcp/pUebPdrb6PY5_mfH/images/inspector/web-monitor-sidebar.png?fit=max&auto=format&n=pUebPdrb6PY5_mfH&q=85&s=2ced9eeefa020be53fe4fe957b7d07c6)

The MCP Inspector web client after a tool call, with the monitoring sidebar pinned and widened so the JSON-RPC exchange stays readable while you work.

## Quickstart

The Inspector requires **Node.js 22.23.4+, 24.22.1+, or 26.12.1+** and runs directly through `npx`. No installation is required:

> [tab] Web
>
> ```bash theme={null}
> # Launch the web UI and connect to a local stdio server
> npx @modelcontextprotocol/inspector node path/to/server/index.js
>
> # Or launch with no target and add servers from the UI
> npx @modelcontextprotocol/inspector
> ```
>
> The command prints a URL carrying a per-launch API token and opens it in your browser (set `MCP_AUTO_OPEN_ENABLED=false` to print the URL without opening it). See [Web client](/docs/2026-07-28/tools/inspector/web).

> [tab] CLI
>
> ```bash theme={null}
> # List a server's tools and exit
> npx @modelcontextprotocol/inspector --cli node path/to/server/index.js --method tools/list
>
> # Call a tool and pipe the result into jq
> npx @modelcontextprotocol/inspector --cli https://api.example.com/mcp --transport http \
>   --method tools/call --tool-name get_weather --tool-arg city=Boston --format json | jq .result
> ```
>
> See [CLI client](/docs/2026-07-28/tools/inspector/cli).

> [tab] TUI
>
> ```bash theme={null}
> npx @modelcontextprotocol/inspector --tui node path/to/server/index.js
> ```
>
> See [TUI client](/docs/2026-07-28/tools/inspector/tui).
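
To confirm the Node.js requirement before launching (in a CI job, for example), you can compare `node --version` against the listed minimums. This is a rough sketch: `node_supported` is a hypothetical helper that compares the version with the minimum listed for its major line, and returns non-zero for a major version that has no listed minimum.

```bash theme={null}
# Hypothetical helper: succeed if a "vMAJOR.MINOR.PATCH" string meets a listed minimum
node_supported() {
  version="${1#v}"        # drop the leading "v"
  major="${version%%.*}"
  rest="${version#*.}"
  minor="${rest%%.*}"
  patch="${rest#*.}"

  # Listed minimums: 22.23.4+, 24.22.1+, 26.12.1+
  case "$major" in
    22) min_minor=23; min_patch=4 ;;
    24) min_minor=22; min_patch=1 ;;
    26) min_minor=12; min_patch=1 ;;
    *) return 1 ;;
  esac

  # A newer minor passes outright; the same minor needs a high enough patch
  [ "$minor" -gt "$min_minor" ] ||
    { [ "$minor" -eq "$min_minor" ] && [ "$patch" -ge "$min_patch" ]; }
}
```

Call it as `node_supported "$(node --version)" || echo "Check the Node.js version against the listed minimums"`.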

### Inspecting published servers

Pass the command that launches the server as the Inspector's arguments, or point it at a remote server with `--server-url`:

> [tab] npm package
>
> ```bash theme={null}
> npx -y @modelcontextprotocol/inspector npx @modelcontextprotocol/server-filesystem ~/Desktop
> ```

> [tab] PyPI package
>
> ```bash theme={null}
> npx @modelcontextprotocol/inspector uvx mcp-server-git --repository ~/code/mcp/servers.git
> ```

> [tab] Remote HTTP server
>
> ```bash theme={null}
> npx @modelcontextprotocol/inspector --server-url https://api.example.com/mcp --transport http
> ```
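
The two forms (launch command or remote URL) can be folded into one entry point. The sketch below is one way to do it: `open_inspector` is a hypothetical name, it assumes every URL target uses the HTTP transport, and it assumes a set `SSH_CONNECTION` variable means there is no local browser to open.

```bash theme={null}
# Hypothetical helper: open the web client for a URL or a launch command
open_inspector() {
  case "${1:-}" in
    http://*|https://*)
      # Assumption: URL targets use the HTTP transport
      url="$1"
      shift
      set -- --server-url "$url" --transport http "$@"
      ;;
  esac

  if [ -n "${SSH_CONNECTION:-}" ]; then
    # Assumption: over SSH, print the URL instead of opening a browser
    MCP_AUTO_OPEN_ENABLED=false npx @modelcontextprotocol/inspector "$@"
  else
    npx @modelcontextprotocol/inspector "$@"
  fi
}
```

For example, `open_inspector https://api.example.com/mcp` targets a remote server, while `open_inspector npx @modelcontextprotocol/server-filesystem ~/Desktop` passes the launch command through untouched.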

Always read a server's own README first, since each server has its own launch command and arguments.
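
Once you have the launch command from the README, a quick `tools/list` through the CLI client can tell you whether it starts and responds. This is a minimal sketch: `smoke_test` is a hypothetical name, and it relies on the CLI exiting non-zero on failures such as an unreachable server or a stdio server that never came up (the [CLI client](/docs/2026-07-28/tools/inspector/cli) page documents the exit codes).

```bash theme={null}
# Hypothetical helper: report whether a server command answers tools/list
smoke_test() {
  # Everything before -- is the target; everything after it is the Inspector's own options
  if npx -y @modelcontextprotocol/inspector --cli "$@" -- --method tools/list > /dev/null; then
    echo "ok: $*"
  else
    echo "failed: $*" >&2
    return 1
  fi
}
```

For example: `smoke_test npx @modelcontextprotocol/server-filesystem ~/Desktop`.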

> [!WARNING]
>
> **The Inspector stores secrets (OAuth tokens, OAuth client secrets, and stdio
> `env:` values) in the OS keychain when one is available.** On a machine with
> no keychain (Linux without libsecret or a Secret Service, headless and SSH
> sessions, Termux, and containers with a mounted volume) they are saved to
> `~/.mcp-inspector/secrets.json` instead, **unencrypted unless you supply a
> key**. See [Where secrets are
> stored](/docs/2026-07-28/tools/inspector/configuration#where-secrets-are-stored)
> for how to get a keychain back, encrypt the file, or keep secrets in memory
> only.
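
To see whether a machine has a secrets file on disk, you can look for it at the path given in the warning. The sketch below uses a hypothetical `check_secrets_file` helper. The file store is used by the automatic fallback and also when `MCP_INSPECTOR_SECRET_STORE=file` picks it outright. The file is written with mode `0600`, which keeps other non-root users out, but it does not encrypt anything.

```bash theme={null}
# Hypothetical helper: detect the secrets file and make it owner-only
check_secrets_file() {
  # Defaults to the documented path; accepts another path as an argument
  file="${1:-$HOME/.mcp-inspector/secrets.json}"
  if [ -f "$file" ]; then
    chmod 600 "$file"   # owner read/write only; the contents are unchanged
    echo "secrets file present: $file"
  else
    echo "no secrets file"
  fi
}
```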

## Launcher flags vs. client flags

`mcp-inspector`, the binary that `npx @modelcontextprotocol/inspector` runs, is a thin launcher. It owns only two things:

1. **The mode flag:** `--web` (default), `--cli`, or `--tui`. Pass at most one; passing two fails with `Specify at most one of --web, --cli, or --tui.`
2. **`-h` / `--help`.**

Everything else (`--catalog`, `--config`, `--server-url`, `--transport`, `--method`, the OAuth flags) is defined by the *client*, not the launcher, and the clients do not all define the same set. The [Configuration and flags](/docs/2026-07-28/tools/inspector/configuration) page groups flags by their owner.
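
Since `--help` is forwarded when a mode flag is present, one rough way to check whether a client defines a flag is to search that client's own help text. In this sketch, `client_has_flag` is a hypothetical helper, and it assumes each client's help lists flags by their long names. It is a plain text match, so a flag that is only mentioned in a description also counts.

```bash theme={null}
# Hypothetical helper: client_has_flag <web|cli|tui> <--flag>
client_has_flag() {
  # Assumption: a flag is followed by a space, comma, "=", or end of line in the help text
  npx @modelcontextprotocol/inspector "--$1" --help 2>&1 |
    grep -E -e "$2([ ,=]|\$)" > /dev/null
}
```

For example, `client_has_flag cli --method && echo yes` checks the CLI client only.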

> [!NOTE]
>
> Mode flags are recognized only at the front of the command line: the first token that isn't `--web` / `--cli` / `--tui` ends mode-flag parsing, and that token and everything after it are forwarded to the client unchanged. That's what lets a literal `--cli` appear later as one of your server's own arguments:
>
> ```bash theme={null}
> mcp-inspector --cli node server.js --cli   # mode is CLI; the trailing --cli goes to server.js
> ```

> [!NOTE]
>
> `--help` behaves differently with and without a mode flag. Without one,
> `-h`/`--help` anywhere on the command line (even after a server command)
> prints the launcher's help and exits. With a mode flag it is forwarded, so
> `mcp-inspector --cli --help` prints the CLI's full flag reference instead.
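
The launcher rules in this section can be sketched as a small shell model. It is not the launcher's source: `launcher_plan` is a hypothetical function that only prints what would happen.

```bash theme={null}
# Hypothetical model of the launcher's argument handling
launcher_plan() {
  mode=""

  # Consume mode flags only at the front of the command line
  while [ $# -gt 0 ]; do
    case "$1" in
      --web|--cli|--tui)
        # At most one mode flag: passing more than one fails
        if [ -n "$mode" ]; then
          echo "Specify at most one of --web, --cli, or --tui." >&2
          return 1
        fi
        mode="${1#--}"
        shift
        ;;
      *) break ;;
    esac
  done

  # Without a mode flag, -h/--help anywhere belongs to the launcher
  if [ -z "$mode" ]; then
    for arg in "$@"; do
      case "$arg" in
        -h|--help) echo "launcher help"; return 0 ;;
      esac
    done
    mode="web"
  fi

  # Everything left is forwarded to the selected client unchanged
  echo "$mode: $*"
}

launcher_plan --cli node server.js --cli   # cli: node server.js --cli
launcher_plan node server.js --help        # launcher help
launcher_plan --cli --help                 # cli: --help
launcher_plan node server.js               # web: node server.js
```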

## Where to go next

> [card] [Web client](/docs/2026-07-28/tools/inspector/web)
>
> A tab-by-tab walkthrough of the graphical inspector.

> [card] [CLI client](/docs/2026-07-28/tools/inspector/cli)
>
> Method reference, output formats, exit codes, and CI recipes.

> [card] [TUI client](/docs/2026-07-28/tools/inspector/tui)
>
> Terminal navigation and keyboard reference.

> [card] [Configuration and flags](/docs/2026-07-28/tools/inspector/configuration)
>
> Catalog vs. config files, the full per-client flag reference, and
> environment variables.

> [card] [Authorization](/docs/2026-07-28/tools/inspector/authorization)
>
> The OAuth flow end to end, mid-session re-authorization, and loopback
> callbacks.

> [card] [Protocol eras](/docs/2026-07-28/tools/inspector/protocol-eras)
>
> Legacy vs. modern (2026-07-28) operation, and how every tab changes between
> protocol eras.

> [card] [mcpdo connection client](/docs/2026-07-28/tools/inspector/mcpdo)
>
> Connect once, then run many commands against a named connection.

> [card] [Load testing](/docs/2026-07-28/tools/inspector/load-testing)
>
> Concurrent and sustained load from the web client, the CLI, or mcpdo, with
> CI thresholds and baselines.

> [card] [Security](/docs/2026-07-28/tools/inspector/security)
>
> The threat model: the web backend's token, Docker, secret storage, stdio
> servers, and the mcpdo daemon.

> [card] [Recipes](/docs/2026-07-28/tools/inspector/recipes)
>
> Importing client configs, reviewing MCP Apps, Docker, and network hosting.

> [card] [Debugging guide](/docs/2026-07-28/tools/debugging)
>
> Broader debugging strategies beyond the Inspector.